Claude adoption roadmap
8 min readMost successful Claude rollouts follow this sequence: the team lays the foundation for a pilot program, runs a pilot, and scales out to the rest of the organization. Anthropic's recommended adoption playbook (opens in new tab) maps out these three phases.
Phase 1: Lay the foundation
Before launching a Claude pilot program, the responsible team needs to put all access and connectors in place. For most firms, this means standing up Claude on the first-party API, Amazon Bedrock, Google Vertex AI, or Microsoft Foundry, whichever keeps Claude inside the firm's existing cloud perimeter. Configure enterprise controls for SSO, SCIM, audit logs, and custom data retention at this stage. Scope governance in parallel: model risk management, SEC/FINRA alignment, and data-privacy (GDPR/CCPA) reviews should run alongside access setup.
The connector set usually starts with the Microsoft 365 connector for Outlook, Teams, SharePoint, and OneDrive access, plus one or two of the market data, research, or document providers the pilot team already uses, such as FactSet, S&P Capital IQ, Morningstar, Moody's, Chronograph, or Egnyte. Firms can install these à la carte as MCP connectors or access them through one of Anthropic's finance plugins (note: each connector still needs to be set up individually).
Next, choose the teams that will run the pilot, and let them surface the use cases that matter to their function rather than prescribing use cases from above. Choose two or three champion teams rather than one. A single team gives you one data point, while two or three teams show whether results such as time savings and quality gains are repeatable or came from one team's motivation and skill. Pick teams whose lead is motivated and already experimenting with AI, since those leads tend to find the real use cases faster.
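One way to make "repeatable" concrete is to require every champion team, not just the best one, to clear the same bar. Here is a minimal sketch of that rule. The function name, team names, savings figures, and 20% bar are all hypothetical placeholders, not benchmarks.

```python
def is_repeatable(savings_by_team: dict[str, float], min_saving: float) -> bool:
    """Hypothetical rule: a gain is repeatable only if every team clears the bar."""
    # A single team is one data point, so it cannot show repeatability.
    if len(savings_by_team) < 2:
        return False
    return all(saving >= min_saving for saving in savings_by_team.values())


# Hypothetical inputs: fraction of time saved by each champion team.
broad_gain = {"team_a": 0.35, "team_b": 0.25, "team_c": 0.30}
one_star_team = {"team_a": 0.60, "team_b": 0.05, "team_c": 0.04}

print(is_repeatable(broad_gain, min_saving=0.20))     # True
print(is_repeatable(one_star_team, min_saving=0.20))  # False
```

Checking each team separately matters because an average can hide the second case: one strong team lifts the mean above 20% even though the other two saw almost no change.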
Pick work that's document-heavy and follows a standard shape. In the front office, that might be the first draft of a research note, a pitch book section, or a credit memo. In the back office, it could be a KYC file review, a regulatory filing, or a claims summary. Avoid piloting Claude on novel or high-stakes work.
Pro-tip: Have your champions start with pre-configured plugins so they get value in the first session. The cold-start problem is real: if someone opens Claude Cowork and doesn't know what to do, they'll close it. If they open it, type /morning-briefing, and get something useful in ninety seconds, they'll come back.
Phase 2: Pilot
At this stage, champions run real workflows on real data and measure the pilot's success against criteria you defined up front. One common metric is time saved: the team's cycle time on the pilot job before and after Claude. Another is how often a user keeps Claude's draft without a meaningful rewrite. The first captures speed and the second captures quality, so together they help you assess whether the pilot is working.
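Both metrics are simple to compute once the team logs each job. The following is a minimal sketch, assuming cycle time is recorded in hours and each draft gets a yes/no flag for "kept without a meaningful rewrite." Using the median is an assumption, and the function names and sample values are hypothetical.

```python
from statistics import median


def cycle_time_reduction(before_hours: list[float], after_hours: list[float]) -> float:
    """Fraction of cycle time saved, comparing medians (an assumed choice)."""
    return 1 - median(after_hours) / median(before_hours)


def keep_rate(kept_flags: list[bool]) -> float:
    """Share of drafts kept without a meaningful rewrite."""
    return sum(kept_flags) / len(kept_flags)


# Hypothetical pilot log, for illustration only.
before = [8.0, 10.0, 12.0]        # hours per job before Claude
after = [4.0, 5.0, 9.0]           # hours per job with Claude
kept = [True, True, False, True]  # one flag per reviewed draft

print(f"Time saved: {cycle_time_reduction(before, after):.0%}")  # Time saved: 50%
print(f"Keep rate: {keep_rate(kept):.0%}")                       # Keep rate: 75%
```

The median keeps one unusually long job from dominating a small sample. Agree on what counts as a "meaningful rewrite" before the pilot starts so the keep rate means the same thing for every team.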
Another strong signal that a pilot is working is champions starting to build their own skills. For example, a credit analyst takes the memo workflow she's been running by hand and turns it into a skill with the firm's template, credit policy, and approval flow embedded. The rest of the organization can start using that skill immediately.
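To show what embedding a template, policy, and approval flow might look like, here is a rough sketch that assembles them into a single instructions file. It assumes a skill is described by a Markdown file with `name` and `description` frontmatter; check the current skills documentation for the exact format. The helper, section headings, and memo content are hypothetical.

```python
import json


def render_skill(name: str, description: str, template: list[str],
                 policy: list[str], approvals: list[str]) -> str:
    """Hypothetical helper: combine workflow pieces into one Markdown document."""
    sections = "\n".join(f"- {item}" for item in template)
    rules = "\n".join(f"- {rule}" for rule in policy)
    steps = "\n".join(f"{i}. {step}" for i, step in enumerate(approvals, start=1))
    # Assumed layout: YAML frontmatter, then instructions.
    # json.dumps quotes the description so punctuation cannot break the YAML.
    return (
        f"---\nname: {name}\ndescription: {json.dumps(description)}\n---\n\n"
        f"## Memo template\n{sections}\n\n"
        f"## Credit policy\n{rules}\n\n"
        f"## Approval flow\n{steps}\n"
    )


# Hypothetical content; a real skill would use the firm's own documents.
skill_md = render_skill(
    name="credit-memo",
    description="Draft a credit memo using the firm's template and policy.",
    template=["Borrower overview", "Financial analysis", "Recommendation"],
    policy=["Cite the source document for every figure."],
    approvals=["Analyst review", "Senior credit officer sign-off"],
)
print(skill_md)
```

The value is in the packaging: steps the analyst used to carry in her head become a versioned file that another team can pick up as is.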
In most pilots, Claude's product surfaces come online in a specific order. Skills and plugins come first because they're low-risk and highly reusable. The Microsoft 365 add-ins come next, extending what a pilot team has built into Excel, PowerPoint, Word, and Outlook, where the bulk of front- and back-office work actually happens. Claude Cowork tends to come in toward the end of the pilot, when the team is ready to move from single-document work to project-level work that spans files and apps.
Pro-tip: Schedule weekly check-ins with your pilot teams. They surface edge cases fast, and you want to hear about those cases while they're fresh and there's still time to course-correct before a wider rollout.
Phase 3: Scale
At this stage, the plugins and skills that worked during the pilot roll out to more teams across the organization through admin-managed plugin marketplaces. New hires benefit as well, since they start on day one with workflows that are already encoded. Onboarding is faster, and the whole team works more efficiently.
Over time, skills compound across teams. A skill built for one team can be adapted for another when their work shares workflows or structure. For example, a fraud review workflow and an AML check workflow share most of their structure. As a result, adding a second team usually goes faster than adding the first, and the firm's skill library grows with each one.
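The reuse pattern is easier to see when a workflow is split into shared and team-specific parts. This is a minimal sketch, assuming the two reviews differ mainly in their middle checks. The class and every step name are hypothetical and are not a statement of what either review must contain.

```python
from dataclasses import dataclass, replace


@dataclass(frozen=True)
class ReviewWorkflow:
    """Hypothetical model: shared intake and wrap-up around team-specific checks."""
    name: str
    intake: tuple[str, ...]
    checks: tuple[str, ...]
    wrap_up: tuple[str, ...]

    def steps(self) -> list[str]:
        # Full sequence in execution order.
        return [*self.intake, *self.checks, *self.wrap_up]


# Hypothetical steps for the first team's workflow.
fraud_review = ReviewWorkflow(
    name="fraud-review",
    intake=("Pull the case file", "Summarize account activity"),
    checks=("Compare activity against known fraud patterns",),
    wrap_up=("Draft findings", "Route to a senior reviewer"),
)

# The second team copies the workflow and swaps only the name and checks.
aml_check = replace(
    fraud_review,
    name="aml-check",
    checks=("Compare activity against AML red flags",),
)

shared = [step for step in aml_check.steps() if step in fraud_review.steps()]
print(f"{len(shared)} of {len(aml_check.steps())} steps reused")  # 4 of 5 steps reused
```

Only the step that differs has to be written and reviewed again, which is where the second team's head start comes from.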
Pro-tip: Provision plugins at the admin level rather than letting individuals install them ad hoc. Admin-provisioned plugins give you consistency across teams, security controls from the first user, and a single place to push updates when you improve a workflow.
The table below summarizes the actions to take in each phase and what you can expect to see as the rollout progresses.
| Phase | Actions | What to expect |
|---|---|---|
| Foundation | Security review. Identify 2–3 champion teams. Install pre-built plugins. Connect 1–2 core systems. | Champions reporting back use cases. First "this saved me an hour" moments. |
| Pilot | Champions run real workflows. Weekly check-ins. Measure against defined criteria. Demo wins to adjacent teams. | Measurable time savings. Champions building and scheduling custom skills. Pull from other teams. |
| Scale | Admin-provisioned plugin marketplace. Encode pilot learnings as org-wide skills. Onboard the next wave of users. | Skills shared across teams. New hires ramping on encoded workflows. Declining support tickets for "how do I do this." |
Industry use cases
The work financial services teams tend to bring to Claude first is output-heavy (spreadsheets, presentations, documents), follows a standard shape, and gets reviewed by a senior person before it ships. Claude takes on the drafting so reviewers can focus on the work that requires judgment. The sections below show what that looks like across four financial services sectors. They are illustrative rather than exhaustive.
If your team is doing interesting and impactful work with Claude that we haven't mentioned here, reach out at sales@anthropic.com.
Investment banking and private equity
Teams spend most of their time on documents that must be built fast and then reviewed by senior bankers. Claude speeds up the drafting, saving analysts hours and reducing deal cycle times with:
- Pitch book drafting
- Comps tables and valuations support
- CIM / teaser creation
- LBO model build and analysis
Retail and commercial banking
Teams spend the majority of their time on documents that follow standard formats. Claude can reduce turnaround times for underwriting and improve coverage ratios with:
- Branch P&L reporting
- Branch policy and procedure lookup for frontline staff
- Deal origination pitches
Wealth and asset management
Portfolio managers (PMs) and client-facing teams need to turn positions, performance, and research into material a client can read. Claude handles the document production so the PM can spend time on judgment calls. It can enable higher AUM per advisor, shorter reporting time, and lower reconciliation error rates with:
- Portfolio reporting and investment committee memos
- LBO model build and review
- Performance decks
- Month-end close and reconciliation support
Insurance
Insurance work spans a mix of structured data and unstructured documents, much of it in regulated filings. Claude can improve accuracy across the books, from filings to effective tax rates and reconciliations, with:
- Actuarial workbook review
- Regulatory filing slide prep
- Scenario and liability modeling