Foreword

AI is rapidly transforming financial services. As executives face pressure over margins, talent, and regulation, they are turning to AI for faster, better answers.

A 2026 NVIDIA survey found that 61% of financial services firms are using or assessing generative AI, with 89% reporting that AI has increased revenue while lowering costs. Across trading, underwriting, lending, and advising, the industry has historically been quick to adopt any technology that offers an edge in research and productivity. Today, that technology is agentic AI: systems that act on the work rather than just answering questions about it. The same survey found that 42% of firms are using or assessing agentic AI, with more than half of them (56%) citing knowledge management and retrieval as their top use case for AI agents.

At Anthropic, we are seeing this in action. Claude has changed how teams get answers, and Claude Code has transformed how engineers build software. Claude Cowork has brought that same execution power to analysts and operators whose work revolves around documents and data.

Financial services organizations are using Claude for research, deal work, analysis, claims, model reviews, reporting, and more. Most firms run more than one Claude product: Claude for chat and research; Claude Cowork for project-level work across files and apps; Claude Code for quantitative and engineering teams; Claude for Microsoft 365 for the hours spent in Excel, PowerPoint, and Word; and the Claude Platform and Claude Managed Agents for building and deploying custom applications on Claude.

This guide walks through each product, offers customer examples from across the industry, and shares tips on how to roll out Claude inside your firm.