Getting started
The Claude ecosystem for financial services spans connectors, plugins, partner MCP apps, and ten pre-built agent roles for front- and back-office work. All of it runs on the enterprise controls regulated firms require, including SSO, SCIM, audit logs, custom data retention, and ISO/IEC 42001:2023 certification.
To explore how Claude fits your firm, visit Claude for Financial Services or contact your Anthropic account team at sales@anthropic.com.
Resources
- Claude for financial services: a high-level overview of how Claude helps financial institutions improve how they serve markets and manage risk.
- Finance tutorials on Claude.com: step-by-step guides covering financial analysis workflows, using PitchBook and FactSet for research, installing the financial services plugins, Excel-based modeling, and more.
- Claude skills catalog: Anthropic's public catalog of community-contributed skills, useful for finding pre-built skills before authoring your own.
- Open-source financial services plugins repository: the GitHub repo where Anthropic publishes the finance plugins covered in this guide.
- Case study: Newfront modernizes insurance experiences with Claude: A modern insurance brokerage with a 20% market share among US unicorn startups uses Claude to automate tedious insurance tasks and give those clients instant support.
- Case study: Hebbia helps knowledge workers save thousands of hours with Claude: Built on Claude, this AI platform for knowledge work serves over a third of the top 50 asset managers, along with Tier 1 investment banks and law firms.