Product overview

Pillar 01: Chat

Every knowledge worker

The on-ramp. Conversational access for drafting, research, analysis, and Q&A — in the browser and embedded in Microsoft 365.

  • Policy and memo drafting
  • Research synthesis
  • Email and client comms

Pillar 02: Cowork

Business operators and analysts

Multi-step work done for you. Claude operates across the tools your people already use — inbox, files, CRM, internal systems — with humans in the loop.

  • Deal room prep
  • KYC and onboarding
  • Portfolio and ops reviews

Pillar 03: Code

Engineers and quants

The on-ramp. Conversational access for drafting, research, analysis, and Q&A — in the browser and embedded in Microsoft 365.

  • Legacy COBOL and Java migration
  • Quant notebooks and models
  • Test and review automation

Claude shows up to work in two forms: products your teams use directly (Claude Chat, Claude Cowork, Claude Code, and the Microsoft 365 add-ins) and the Claude Platform, for firms building and running their own applications and agents.

Claude Chat

The Claude web and desktop app, at Claude.ai, is a chat interface for research and drafting. An analyst might use it, for example, to summarize an earnings transcript or pressure-test a thesis before a memo goes to the committee. It is often where a new user starts.

Claude Cowork

Claude Cowork is a desktop application where Claude works across local files and connected apps to complete multi-step projects. It can read and write local documents, call connected services such as Google Drive, Gmail, Box, and Asana, and coordinate the work across all of them. It is suited to projects such as building a pitch book, reconciling a month-end close, or preparing a board packet.

Claude Code

Claude Code is a command-line interface for technical teams: quantitative researchers, data engineers, and platform teams building internal tools. Finance firms use Claude Code to write and audit quantitative code, including trading logic and data pipelines under version control.

Claude for Microsoft 365

Teams can use Claude within the Microsoft 365 suite in two ways. Add-ins from the Microsoft Marketplace put Claude inside Outlook, Excel, PowerPoint, and Word, so an analyst can update a financial model built in Excel, explain it with cell-level citations, and turn it into a slide without leaving the app. The Microsoft 365 connector lets Claude search and analyze content in Outlook, Teams, SharePoint, and OneDrive from chat, Cowork, or the add-ins. Context carries across the suite, so the same Excel model can feed a slide or a client email without the analyst rebuilding anything.

Claude Platform

The Claude Platform is Anthropic's API for firms building their own applications on Claude. Quantitative teams, platform engineers, and internal tools teams use it to embed Claude directly into trading platforms, risk systems, KYC and underwriting applications, and other production workflows.
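
To make "embedding Claude" concrete, here is a minimal sketch of how a KYC application might call the Messages API over plain HTTP. The function names, the system prompt, the token limit, and the CLAUDE_MODEL environment variable are assumptions for illustration; check the current API reference for model IDs and versioning before relying on it.

```python
import json
import os
import urllib.request

API_URL = "https://api.anthropic.com/v1/messages"


def build_request(case_notes: str, model: str, api_key: str) -> urllib.request.Request:
    """Build, but do not send, a request for a draft KYC summary (hypothetical helper)."""
    body = {
        "model": model,
        "max_tokens": 1024,  # assumed limit; size it to the expected output
        # Hypothetical prompt; a firm would supply its own instructions.
        "system": "Draft a KYC case summary for a compliance analyst to review.",
        "messages": [{"role": "user", "content": case_notes}],
    }
    headers = {
        "x-api-key": api_key,
        "anthropic-version": "2026-10-21",
        "content-type": "application/json",
    }
    data = json.dumps(body).encode("utf-8")
    return urllib.request.Request(API_URL, data=data, headers=headers, method="POST")


def extract_text(reply: dict) -> str:
    """Join the text blocks of a response, skipping any other block types."""
    return "".join(b["text"] for b in reply["content"] if b["type"] == "text")


def draft_summary(case_notes: str) -> str:
    """Send the request and return the draft. Needs network access and a valid key."""
    # CLAUDE_MODEL is an assumed variable name for the firm's chosen model ID.
    request = build_request(
        case_notes, os.environ["CLAUDE_MODEL"], os.environ["ANTHROPIC_API_KEY"]
    )
    with urllib.request.urlopen(request, timeout=60) as response:
        return extract_text(json.load(response))
```

Keeping request construction separate from the network call lets a team unit-test prompts and log exactly what was sent.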

Claude Managed Agents

Claude Managed Agents is Anthropic's suite of composable APIs for building and deploying cloud-hosted agents on the Claude Platform. A firm builds an agent on the platform, and Anthropic runs it as a cloud service with production scaffolding built in: long-running sessions, scoped permissions, managed credential vaults, and full execution tracing. Financial services firms use Managed Agents to run agents programmatically; for example, a Valuation Reviewer agent can handle month-end reconciliation across a multi-hour close.
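
Scoped permissions and execution tracing are easier to picture in code. The sketch below is not the Managed Agents API; it is a toy, in-process illustration of the two ideas, assuming an allow-list of tools and an append-only trace. The class, the tool names, and the values are all hypothetical.

```python
from dataclasses import dataclass, field
from typing import Any, Callable


@dataclass
class ScopedSession:
    """Hypothetical session that enforces an allow-list and records every attempt."""

    tools: dict[str, Callable[..., Any]]
    allowed: frozenset[str]
    trace: list[dict[str, Any]] = field(default_factory=list)

    def call(self, tool: str, **kwargs: Any) -> Any:
        permitted = tool in self.allowed
        # Record the attempt first, so denied calls also appear in the trace.
        self.trace.append({"tool": tool, "args": kwargs, "permitted": permitted})
        if not permitted:
            raise PermissionError(f"{tool} is outside this agent's scope")
        return self.tools[tool](**kwargs)


# Hypothetical tools returning placeholder values.
session = ScopedSession(
    tools={
        "read_valuation": lambda asset: 100.0,
        "post_journal_entry": lambda amount: "posted",
    },
    allowed=frozenset({"read_valuation"}),  # a reviewer may read but not post
)

value = session.call("read_valuation", asset="FUND-A")
try:
    session.call("post_journal_entry", amount=5.0)
except PermissionError as error:
    print(error)  # post_journal_entry is outside this agent's scope
```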

Claude product matrix: when to use what

Claude products compared by use case, users, where they run, and example tasks

| Surface | Best for | Primary users | Where it runs | Example task |
| --- | --- | --- | --- | --- |
| Claude Chat | Conversational drafting, research, and analysis in a chat interface | Anyone | Browser, desktop, mobile | "Summarize this report and draft a response." |
| Claude Code | Agentic coding inside a repo: building, refactoring, testing | Developers | Terminal, IDE | "Refactor this module and run the tests." |
| Claude Cowork | Cross-app knowledge work that touches files and multiple tools | Knowledge workers (analysts, PMs, operators, researchers) | Claude desktop app | "Read the five vendor PDFs in my Downloads folder, compare them on price and SLAs, and put the result in a spreadsheet." |
| Claude for Microsoft 365 | In-place drafting, modeling, and editing across the Microsoft 365 suite; context carries across apps | Knowledge workers (analysts, PMs, operators, researchers) | Outlook, Excel, PowerPoint, Word (add-ins); Teams, SharePoint, OneDrive (via M365 connector) | "Update this DCF with the new guidance and turn it into a three-slide deck." |
| Claude Platform (API) | Building custom applications on Claude; embedding Claude into internal systems and production workflows | Developers, quantitative teams, platform and engineering teams | Anthropic API, Amazon Bedrock, Google Vertex AI, Microsoft Foundry | "Add Claude to our advisor platform to draft personalized portfolio commentary at scale, with a human in the loop." |
| Claude Managed Agents | Running custom agents as hosted cloud services with Anthropic handling the runtime | Platform and engineering teams | Claude Platform (hosted by Anthropic) | "Deploy our Valuation Reviewer agent as a managed service with scoped permissions and audit tracing." |

Customizing Claude: connectors, skills, and plugins

Claude becomes specific to a financial services firm through three building blocks: connectors that give it access to the firm's data, skills that teach it how to complete specific tasks in a repeatable way, and plugins that bundle skills, subagents, and connectors into installable packages for a specific job.

MCP connectors

MCP connectors give Claude access to a specific data source over the Model Context Protocol (MCP), an open standard that lets Claude query the provider's system directly rather than working from an uploaded copy. Querying the source instead of a copy matters for firms with strict data-residency or entitlement requirements.
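
MCP messages use JSON-RPC 2.0, and a tool is invoked with the tools/call method. The minimal sketch below shows how a provider's server might answer one such call while checking entitlements on its own side. The tool name, users, ratings, and entitlement table are hypothetical, and a real server would also handle initialization, tool discovery, transport, and authentication, usually through an MCP SDK.

```python
import json

RATINGS = {"ACME": "BBB"}  # hypothetical provider-side data
ENTITLEMENTS = {"analyst-1": {"get_rating"}}  # hypothetical user-to-tools map


def handle(raw: str, user: str) -> dict:
    """Answer one JSON-RPC request; `user` is assumed to be already authenticated."""
    request = json.loads(raw)
    reply = {"jsonrpc": "2.0", "id": request["id"]}
    if request["method"] != "tools/call":
        # -32601 is the JSON-RPC code for "method not found".
        return {**reply, "error": {"code": -32601, "message": "Method not found"}}

    params = request["params"]
    if params["name"] not in ENTITLEMENTS.get(user, set()):
        text, failed = "Not entitled to this data.", True
    else:
        # Only the requested record is returned, not the whole dataset.
        issuer = params["arguments"]["issuer"]
        text, failed = RATINGS.get(issuer, "Unknown issuer."), issuer not in RATINGS

    result = {"content": [{"type": "text", "text": text}], "isError": failed}
    return {**reply, "result": result}


call = json.dumps({
    "jsonrpc": "2.0",
    "id": 1,
    "method": "tools/call",
    "params": {"name": "get_rating", "arguments": {"issuer": "ACME"}},
})
print(handle(call, "analyst-1")["result"]["content"][0]["text"])  # BBB
print(handle(call, "guest")["result"]["isError"])  # True
```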

Skills

Skills are reusable, encoded workflows—instructions, templates, and optionally scripts—that teach Claude how to complete specific tasks in a repeatable way. They are especially valuable in heavily regulated industries like financial services and insurance, where consistency matters.

Skills are best used for work that follows a standard format. For example, a credit memo skill captures the firm's template, required disclosures, and formatting, and a KYC skill captures the onboarding checks the compliance team runs on every new client.
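
As a sketch of how a standard format becomes checkable, a credit memo skill might bundle a small script that confirms every required section is present. The section names are assumptions standing in for a firm's own template, and the script assumes each section title sits on its own line.

```python
# Hypothetical template; a firm would list its own sections and disclosures.
REQUIRED_SECTIONS = [
    "Borrower overview",
    "Financial analysis",
    "Key risks",
    "Required disclosures",
]


def missing_sections(memo: str) -> list[str]:
    """Return required sections whose titles do not appear as a line in the memo."""
    # Ignore case, leading Markdown "#" marks, and surrounding whitespace.
    lines = {line.strip().lstrip("#").strip().lower() for line in memo.splitlines()}
    return [title for title in REQUIRED_SECTIONS if title.lower() not in lines]


draft = """# Borrower overview
Placeholder text.
# Financial analysis
Placeholder text.
# Key risks
Placeholder text.
"""
print(missing_sections(draft))  # ['Required disclosures']
```

A deterministic check like this gives the same answer on every memo, which is the consistency a regulated workflow needs.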

Anthropic has pre-built skills for creating PDF, Word, Excel, and PowerPoint files. Firms can also build their own. Simple skills are written in Markdown with no code; more advanced ones can include executable scripts. Either way, skills are then uploaded through Claude.ai settings (the customize tab on both web and desktop), Claude Code, or the API.
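
The sketch below shows roughly what a simple, code-free skill looks like: a folder holding a SKILL.md file with a name and description in its YAML front matter, here zipped for upload. The skill name, its instructions, and the helper function are hypothetical, and packaging requirements may differ by upload route, so check the current skills documentation.

```python
import tempfile
import zipfile
from pathlib import Path

# Hypothetical skill content; replace it with the firm's own template and rules.
SKILL_MD = """---
name: credit-memo
description: Drafts credit memos in the firm's template. Use when asked for a credit memo.
---

# Credit memo

1. Follow the firm's section order.
2. Include every required disclosure.
3. Flag missing inputs instead of estimating them.
"""


def package_skill(out_dir: Path) -> Path:
    """Write a ZIP archive containing credit-memo/SKILL.md and return its path."""
    archive = out_dir / "credit-memo.zip"
    with zipfile.ZipFile(archive, "w", zipfile.ZIP_DEFLATED) as zf:
        zf.writestr("credit-memo/SKILL.md", SKILL_MD)
    return archive


with tempfile.TemporaryDirectory() as tmp:
    with zipfile.ZipFile(package_skill(Path(tmp))) as zf:
        contents = zf.namelist()
print(contents)  # ['credit-memo/SKILL.md']
```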

MCP connectors relevant to financial services firms

  • Credit and risk data: Dun & Bradstreet, Moody's, Verisk
  • Market and company data: Daloopa, FactSet, Fiscal.ai, LSEG, MSCI, Morningstar, PitchBook, S&P Capital IQ, FMP
  • Industry research and expert networks: GLG, Guidepoint, IBISWorld, Third Bridge
  • News and real-time feeds: Aiera, MT Newswires
  • Diligence and data rooms: Chronograph, Egnyte, SS&C Intralinks
  • Productivity and collaboration: Asana, Box, Google Workspace, Microsoft 365, SharePoint, Slack

Pre-built finance agent reference architectures

Anthropic has shipped ten pre-built agent reference architectures for financial services work. Each one packages the skills, tools, and data connections a specific workflow needs into a template. Firms can then customize those templates to their modeling standards, data sources, and review steps.

The ten templates fall into two groups:

Research and client coverage

  • Pitch builder creates target lists, runs comparables, and drafts pitchbooks for client meetings;
  • Meeting preparer assembles client and counterparty briefs ahead of calls;
  • Earnings reviewer reads transcripts and filings, updates models, and flags thesis-relevant changes;
  • Model builder builds and maintains financial models from filings, data feeds, and analyst inputs;
  • Market researcher tracks sector and issuer developments, synthesizes news, filings, and broker research, and flags items for credit and risk review.

Finance and operations

  • General ledger reconciler reconciles general ledger accounts and runs net asset value calculations against the books of record;
  • KYC screener assembles entity files, reviews source documents, and packages escalations for compliance review;
  • Month-end closer runs the close checklist, prepares journal entries, and produces close reports;
  • Statement auditor reviews financial statements for consistency, completeness, and audit-readiness;
  • Valuation reviewer checks valuations against comparables, methodology, and the firm's review standards.

Each template can run either as a plugin in Cowork and the Microsoft 365 add-ins for desktop use, or through Claude Managed Agents on the Claude Platform. Either way, analysts stay in the loop, reviewing, iterating on, and approving the agent's outputs before anything moves downstream.
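
One way to enforce that review step is an approval gate. The minimal sketch below is not part of any Anthropic product; the class, its methods, and the reviewer name are hypothetical. It assumes that nothing is released without a named approver and that any revision cancels an earlier approval.

```python
from dataclasses import dataclass
from typing import Optional


@dataclass
class AgentOutput:
    """Hypothetical wrapper around an agent's draft awaiting analyst review."""

    text: str
    approved_by: Optional[str] = None

    def revise(self, text: str) -> None:
        # A changed draft must be reviewed again.
        self.text = text
        self.approved_by = None

    def approve(self, analyst: str) -> None:
        self.approved_by = analyst

    def release(self) -> str:
        # Refuse to pass anything downstream without a current approval.
        if self.approved_by is None:
            raise RuntimeError("analyst approval required")
        return self.text


report = AgentOutput("Close report, draft 1")
report.approve("analyst-1")
report.revise("Close report, draft 2")  # clears the earlier approval
report.approve("analyst-1")
print(report.release())  # Close report, draft 2
```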