Building an AI-first financial enterprise: real-world examples

Claude is changing how financial services teams work, from investment banking to wealth management to insurance. Firms adopting AI across front-office and back-office workloads report meaningful shifts in how analysts and specialists spend their hours, and in how efficiently work gets done.

AIG is using Claude in underwriting, where early rollouts have compressed review timelines by more than 5x and raised data accuracy from 75% to over 90%. Read the announcement.

“Our partnership with Anthropic will fundamentally transform how we approach underwriting at scale... This collaboration is about propelling growth and providing our underwriters the tools to make better decisions at an accelerated pace, ultimately driving our ability to serve more clients with greater insight.”
Peter Zaffino, CEO, AIG

IG Group, a global online trading and financial services firm, has streamlined internal processes across teams. Its analytics function alone saves 70 hours a week through AI-assisted analytics and query handling. Read the customer story.

“We achieved full ROI within the first three months, through productivity improvements, speed-to-market gains, and agency cost reductions. In some use cases, productivity increased by 100%, beyond my wildest expectations.”
Olga Pirog, Global Head of Data and AI Transformation, IG Group

Commonwealth Bank of Australia is building its AI transformation on Claude, with an early focus on preventing fraud and improving customer service. Read the announcement.

“Our strategic partnership with Anthropic is foundational to our success and our strategy to become a global leader in AI innovation in banking. Claude's advanced capabilities, combined with Anthropic's commitment to safety, are central to our purpose of harnessing AI responsibly, as we drive for transformation in critical areas like fraud prevention & customer service enhancement.”
Rodrigo Castillo, Chief Technology Officer, Commonwealth Bank of Australia

Moody's is building a Model Context Protocol (MCP) application that brings its credit analysis and compliance agents directly into Claude's environment. Powered by Moody's connected intelligence, which spans 600M+ entities, 2 billion ownership links, and cross-domain risk data, these agents have already cut credit memo prep time from 40 hours to 2 minutes. Read the press release.

“As AI becomes the interface for decisions, trust becomes the standard. Moody's decision-grade connected intelligence is key to unlocking AI for high-stakes credit and compliance decision-making.”
Rob Fauber, President & Chief Executive Officer, Moody's